# Claude Code Infrastructure (AWS CDK)

This directory contains the AWS CDK infrastructure code for deploying the Claude Code Agent.

## Architecture

The CDK stack creates:

### Core Resources
- **ECS Fargate Cluster**: Managed container orchestration
- **ECS Service**: Always-on container (desiredCount: 1)
- **ECR Repository**: Container image storage
- **EFS File System**: Persistent file storage with daily backups

### Security
- **IAM Roles**: Task execution role and task role with least privilege
- **Secrets Manager**: Stores Anthropic API key securely
- **VPC**: Uses existing default VPC with security groups

### Observability
- **CloudWatch Log Group**: Container logs with configurable retention
- **CloudWatch Alarms**: CPU and memory utilization alerts
- **Container Insights**: Detailed ECS metrics

### Backup
- **AWS Backup**: Daily EFS backups (35-day retention)
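
Once the stack is deployed, one way to compare this list with what was actually created is to count the stack's resources by CloudFormation type. This is a minimal sketch: `stack_resource_types` is a hypothetical helper, and the stack name `claude-code-dev` is assumed to match a default deployment.

```bash
# Hypothetical helper: count a stack's resources, grouped by CloudFormation type
stack_resource_types() {
  aws cloudformation list-stack-resources \
    --stack-name "$1" \
    --query 'StackResourceSummaries[].[ResourceType]' \
    --output text | sort | uniq -c
}

# Usage (assumed stack name): stack_resource_types claude-code-dev
```

The default VPC should not appear in the output, because the stack uses it rather than creating it.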

## Quick Start

### Prerequisites

```bash
# Install dependencies
npm install

# Configure AWS credentials
aws configure

# Bootstrap CDK (once per AWS account and Region)
cdk bootstrap
```
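
To check whether the current account and Region are already bootstrapped, you can look for the bootstrap stack. This sketch assumes the default stack name, `CDKToolkit`; `is_bootstrapped` is a hypothetical helper.

```bash
# Hypothetical helper: succeed if the bootstrap stack can be described
# Assumption: the stack uses the default name unless one is passed as $1
is_bootstrapped() {
  aws cloudformation describe-stacks \
    --stack-name "${1:-CDKToolkit}" >/dev/null 2>&1
}

# Usage: is_bootstrapped || cdk bootstrap
```

The check also fails when credentials are missing or expired, so confirm those first if the result is surprising.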

### Deploy

```bash
# Preview changes
cdk diff

# Deploy to AWS
cdk deploy

# Deploy with custom configuration
cdk deploy -c projectName=my-agent -c environment=prod
```

### Configuration Options

Pass these options with the `-c` (`--context`) flag:

| Option | Default | Description |
|--------|---------|-------------|
| `projectName` | `claude-code` | Project name prefix |
| `environment` | `dev` | Environment (dev/staging/prod) |
| `cpu` | `2048` | CPU units (1024 = 1 vCPU) |
| `memory` | `8192` | Memory in MB |
| `useFargateSpot` | `false` | Use Spot instances (60% cheaper) |
| `logRetentionDays` | `7` | CloudWatch log retention |

Examples:

```bash
# Production deployment with more resources
cdk deploy \
  -c projectName=claude-code \
  -c environment=prod \
  -c cpu=4096 \
  -c memory=16384

# Cost-optimized deployment
cdk deploy \
  -c useFargateSpot=true \
  -c cpu=1024 \
  -c memory=4096 \
  -c logRetentionDays=3
```
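
Fargate accepts only certain `cpu` and `memory` pairs, so it can help to check a pair before deploying. In this sketch, `valid_fargate_size` is a hypothetical helper, and the ranges are assumed from the Fargate task size table for Linux tasks; confirm them against the current ECS documentation.

```bash
# Hypothetical helper: succeed if the cpu (units) / memory (MB) pair is allowed
# Assumption: ranges follow the Fargate Linux task size table
valid_fargate_size() {
  local cpu=$1 mem=$2 min max step
  case "$cpu" in
    256)   case "$mem" in 512|1024|2048) return 0 ;; *) return 1 ;; esac ;;
    512)   min=1024;  max=4096;   step=1024 ;;
    1024)  min=2048;  max=8192;   step=1024 ;;
    2048)  min=4096;  max=16384;  step=1024 ;;
    4096)  min=8192;  max=30720;  step=1024 ;;
    8192)  min=16384; max=61440;  step=4096 ;;
    16384) min=32768; max=122880; step=8192 ;;
    *)     return 1 ;;
  esac
  # Memory must be in range and a multiple of the step size
  [ "$mem" -ge "$min" ] && [ "$mem" -le "$max" ] && [ $((mem % step)) -eq 0 ]
}

# Usage: valid_fargate_size 4096 16384 && cdk deploy -c cpu=4096 -c memory=16384
```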

## Useful Commands

```bash
# List all stacks
cdk list

# Show synthesized CloudFormation template
cdk synth

# Compare the deployed stack with your local code
cdk diff

# Deploy stack
cdk deploy

# Destroy stack (WARNING: deletes resources)
cdk destroy
```

## Stack Outputs

After deployment, CDK outputs these values:

- **EcrRepositoryUri**: Push Docker images here
- **EcsClusterName**: ECS cluster name
- **EcsServiceName**: ECS service name
- **EfsFileSystemId**: EFS filesystem ID
- **LogGroupName**: CloudWatch log group
- **AnthropicApiKeySecretArn**: Secret ARN (set value manually)

Save these outputs; the post-deployment steps use them.
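
The values can also be read back from CloudFormation at any time. This sketch assumes the output keys match the names listed above and that the stack is named `claude-code-dev`; `stack_output` is a hypothetical helper.

```bash
# Hypothetical helper: print one output value ($2) from a stack ($1)
# Assumption: the CloudFormation OutputKey equals the name listed above
stack_output() {
  aws cloudformation describe-stacks \
    --stack-name "$1" \
    --query "Stacks[0].Outputs[?OutputKey=='$2'].OutputValue" \
    --output text
}

# Usage (assumed stack name):
#   ECR_URI=$(stack_output claude-code-dev EcrRepositoryUri)
```

Alternatively, `cdk deploy --outputs-file outputs.json` writes all outputs to a file at deploy time.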

## Post-Deployment Steps

### 1. Set Anthropic API Key

```bash
# Get secret ARN from outputs
aws secretsmanager put-secret-value \
  --secret-id <AnthropicApiKeySecretArn> \
  --secret-string "your-api-key-here"
```
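
Typing the key as an argument leaves it in your shell history. One way to avoid that is to prompt for it and pass it on standard input. This sketch assumes Bash on Linux or macOS (for `/dev/stdin`); `set_api_key` is a hypothetical helper.

```bash
# Hypothetical helper: prompt for the key and store it in secret $1
set_api_key() {
  local key
  read -rsp "Anthropic API key: " key   # -s hides the typed characters
  echo >&2                              # finish the prompt line
  # printf '%s' avoids storing a trailing newline in the secret
  printf '%s' "$key" | aws secretsmanager put-secret-value \
    --secret-id "$1" \
    --secret-string file:///dev/stdin
}

# Usage: set_api_key "<AnthropicApiKeySecretArn>"
```

If the task definition injects the secret as an environment variable, running tasks keep the old value until they are replaced.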

### 2. Build and Push Docker Image

```bash
# From project root
docker build -t claude-code-agent:latest .

# Tag for ECR
ECR_URI=<EcrRepositoryUri>
docker tag claude-code-agent:latest $ECR_URI:latest

# Login to ECR
aws ecr get-login-password --region us-east-1 | \
  docker login --username AWS --password-stdin $ECR_URI

# Push
docker push $ECR_URI:latest
```

### 3. Deploy Service

```bash
# Force new deployment to use the image
aws ecs update-service \
  --cluster <EcsClusterName> \
  --service <EcsServiceName> \
  --force-new-deployment
```
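
`update-service` returns before the new task is running. To confirm the rollout, you can wait for the service to stabilize and then read recent logs. This sketch assumes AWS CLI v2 (for `aws logs tail`); `wait_and_tail` is a hypothetical helper.

```bash
# Hypothetical helper: wait for the rollout, then print recent container logs
# Arguments: cluster name, service name, log group name
wait_and_tail() {
  # Stop early if the waiter fails or times out
  aws ecs wait services-stable --cluster "$1" --services "$2" || return 1
  aws logs tail "$3" --since 10m
}

# Usage: wait_and_tail "<EcsClusterName>" "<EcsServiceName>" "<LogGroupName>"
```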

## Cost Estimation

### Default Configuration (2 vCPU, 8 GB)

| Resource | Monthly Cost |
|----------|-------------|
| ECS Fargate | ~$85 |
| EFS (50 GB) | ~$15 |
| CloudWatch Logs | ~$3 |
| Secrets Manager | ~$0.40 |
| Backup | ~$2 |
| **Total** | **~$105** |
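
The Fargate line is roughly (vCPUs × vCPU-hour rate + GB × GB-hour rate) × hours per month. The sketch below reproduces it. The two rates are assumed `us-east-1` Linux/x86 on-demand prices and may be out of date, 730 hours per month is an approximation, and `fargate_monthly_cost` is a hypothetical helper.

```bash
# Hypothetical helper: estimate monthly USD for one always-on task
# Arguments: vCPUs, memory in GB, optional discount in percent
fargate_monthly_cost() {
  awk -v cpu="$1" -v gb="$2" -v off="${3:-0}" 'BEGIN {
    vcpu_hour = 0.04048    # assumed USD per vCPU-hour
    gb_hour   = 0.004445   # assumed USD per GB-hour
    hours     = 730        # approximate hours per month
    printf "%.2f\n", (cpu * vcpu_hour + gb * gb_hour) * hours * (1 - off / 100)
  }'
}

fargate_monthly_cost 2 8   # prints 85.06
```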

### Optimized Configuration (1 vCPU, 4 GB, Spot)

| Resource | Monthly Cost |
|----------|-------------|
| ECS Fargate Spot | ~$35 |
| EFS (50 GB) | ~$15 |
| CloudWatch Logs (3 days) | ~$1 |
| Secrets Manager | ~$0.40 |
| Backup | ~$2 |
| **Total** | **~$53** |

## Updating the Stack

### Change Resources

1. Edit `lib/claude-code-stack.ts`
2. Run `cdk diff` to preview changes
3. Run `cdk deploy` to apply
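
Steps 2 and 3 can be combined so that a deployment runs only when the diff is non-empty. This is a minimal sketch built on `cdk diff --fail`, which exits non-zero when it finds differences; `deploy_if_changed` is a hypothetical helper.

```bash
# Hypothetical helper: deploy only when cdk diff does not exit cleanly
# Extra arguments (such as -c options) are passed to both commands
deploy_if_changed() {
  if cdk diff --fail "$@"; then
    echo "No changes to deploy"
  else
    cdk deploy "$@"
  fi
}

# Usage: deploy_if_changed -c environment=dev
```

A failed `cdk diff` (for example, a compile error) also exits non-zero, so read its output rather than treating every failure as a pending change.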

### Add New Resources

```typescript
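// In lib/claude-code-stack.ts

// At the top of the file (skip any import that already exists)
import * as cdk from 'aws-cdk-lib';
import * as sns from 'aws-cdk-lib/aws-sns';

// Inside the stack constructor: add an SNS topic for alerts
const alertTopic = new sns.Topic(this, 'AlertTopic', {
  topicName: `${projectName}-${environment}-alerts`,
});

// Send the memory alarm to the topic (repeat for each alarm that should notify)
memoryAlarm.addAlarmAction(new cdk.aws_cloudwatch_actions.SnsAction(alertTopic));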
```
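
A topic notifies no one until it has a subscriber. After deploying, you could subscribe an email address as sketched here. It assumes the topic name from the example above, the standard `aws` partition, and a Region set in your CLI profile; `subscribe_alerts` and the address are hypothetical.

```bash
# Hypothetical helper: subscribe an email address to the alert topic
# Arguments: projectName, environment, email address
subscribe_alerts() {
  local region account
  region=$(aws configure get region)   # assumes the profile sets a Region
  account=$(aws sts get-caller-identity --query Account --output text)
  aws sns subscribe \
    --topic-arn "arn:aws:sns:${region}:${account}:$1-$2-alerts" \
    --protocol email \
    --notification-endpoint "$3"
}

# Usage (placeholder address): subscribe_alerts claude-code dev ops@example.com
```

SNS sends a confirmation email, and the subscription stays pending until the link in it is followed.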

## Multi-Environment Deployment

Deploy separate stacks for dev/staging/prod:

```bash
# Development
cdk deploy -c environment=dev

# Staging
cdk deploy -c environment=staging -c cpu=2048 -c memory=8192

# Production
cdk deploy -c environment=prod -c cpu=4096 -c memory=16384
```
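
To avoid deploying an environment with the wrong size, the commands above can be wrapped so that each environment name maps to its settings. This sketch reuses the sizes shown above (dev uses the defaults); `deploy_env` is a hypothetical helper.

```bash
# Hypothetical helper: deploy one environment with its CPU and memory settings
deploy_env() {
  local cpu memory
  case "$1" in
    dev|staging) cpu=2048; memory=8192 ;;
    prod)        cpu=4096; memory=16384 ;;
    *)           echo "Unknown environment: $1" >&2; return 1 ;;
  esac
  cdk deploy -c "environment=$1" -c "cpu=$cpu" -c "memory=$memory"
}

# Usage: deploy_env staging
```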

Each environment gets:
- Separate ECS cluster
- Separate EFS filesystem
- Separate log groups
- Isolated resources

## Troubleshooting

### CDK Deploy Fails

```bash
# Re-run the CDK bootstrap (creates or updates the bootstrap stack)
cdk bootstrap

# Verify AWS credentials
aws sts get-caller-identity

# Check CDK version
cdk --version  # Should be 2.115.0+

# Remove the synthesized output and regenerate it
rm -rf cdk.out
cdk synth
```

### Stack Updates Fail

```bash
# View stack events
aws cloudformation describe-stack-events \
  --stack-name claude-code-dev

# Roll back a stack left in UPDATE_FAILED (e.g., after deploying with --no-rollback)
aws cloudformation rollback-stack \
  --stack-name claude-code-dev
```
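
The right recovery command depends on the stack status. This sketch prints only the failed events and then picks a command for the two common stuck states; `recover_stack` is a hypothetical helper and does not cover every status.

```bash
# Hypothetical helper: show failed events, then try to unstick stack $1
recover_stack() {
  local stack_status
  aws cloudformation describe-stack-events --stack-name "$1" \
    --query "StackEvents[?ends_with(ResourceStatus, 'FAILED')].[LogicalResourceId, ResourceStatusReason]" \
    --output text
  stack_status=$(aws cloudformation describe-stacks --stack-name "$1" \
    --query 'Stacks[0].StackStatus' --output text)
  case "$stack_status" in
    # The update stopped without rolling back
    UPDATE_FAILED)          aws cloudformation rollback-stack --stack-name "$1" ;;
    # The rollback itself failed and needs to be resumed
    UPDATE_ROLLBACK_FAILED) aws cloudformation continue-update-rollback --stack-name "$1" ;;
    *)                      echo "No action for status: $stack_status" ;;
  esac
}

# Usage: recover_stack claude-code-dev
```

A resumed rollback usually fails again until the cause shown in the failed events is fixed.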

### Can't Delete Stack

```bash
# Some resources might be retained (EFS, ECR)
# Delete them manually first

# EFS
aws efs delete-file-system --file-system-id fs-XXXXX

# ECR (delete all images first)
aws ecr delete-repository \
  --repository-name claude-code-dev \
  --force

# Then retry
cdk destroy
```
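
EFS refuses to delete a file system that still has mount targets, and mount targets are removed asynchronously. The full sequence might look like this sketch, which assumes the ECS service is already stopped. `delete_efs` is a hypothetical helper, and the five-minute timeout is an arbitrary choice.

```bash
# Hypothetical helper: delete all mount targets, wait, then delete the file system
# WARNING: this permanently deletes the data in the file system
delete_efs() {
  local fs=$1 mt count
  for mt in $(aws efs describe-mount-targets --file-system-id "$fs" \
      --query 'MountTargets[].MountTargetId' --output text); do
    aws efs delete-mount-target --mount-target-id "$mt"
  done
  # Poll up to 60 times, 5 seconds apart (assumed timeout)
  for _ in $(seq 60); do
    count=$(aws efs describe-file-systems --file-system-id "$fs" \
      --query 'FileSystems[0].NumberOfMountTargets' --output text)
    if [ "$count" = "0" ]; then
      aws efs delete-file-system --file-system-id "$fs"
      return
    fi
    sleep 5
  done
  echo "Mount targets for $fs were not removed in time" >&2
  return 1
}

# Usage: delete_efs "<EfsFileSystemId>"
```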

## Best Practices

1. **Use Context Variables**: Pass configuration with `-c` instead of hardcoding values
2. **Tag Resources**: All resources are tagged with Project/Environment
3. **Enable Removal Protection**: Use the RETAIN removal policy for production EFS and ECR
4. **Use Secrets Manager**: Never hardcode API keys
5. **Enable Container Insights**: Collect detailed ECS metrics
6. **Set Up Alarms**: Monitor resource utilization
7. **Pin Versions**: Lock the CDK version in `package.json`
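
The tags make it possible to list everything that belongs to one environment. This sketch filters on the `Project` and `Environment` tags; `list_tagged` is a hypothetical helper.

```bash
# Hypothetical helper: print the ARN of each resource carrying both tags
# Arguments: the Project tag value ($1) and the Environment tag value ($2)
list_tagged() {
  aws resourcegroupstaggingapi get-resources \
    --tag-filters "Key=Project,Values=$1" "Key=Environment,Values=$2" \
    --query 'ResourceTagMappingList[].[ResourceARN]' \
    --output text
}

# Usage: list_tagged <ProjectTagValue> <EnvironmentTagValue>
```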

## Security

### IAM Roles

The stack creates two roles:

**Execution Role**: Pulls images, writes logs
- `AmazonECSTaskExecutionRolePolicy`
- `secretsmanager:GetSecretValue`

**Task Role**: Container permissions
- `logs:CreateLogStream`, `logs:PutLogEvents`
- `cloudwatch:PutMetricData` (scoped to the `ClaudeCodeAgent` namespace)
- `elasticfilesystem:Client*` (scoped to the stack's EFS file system)
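
One way to spot-check the split between the two roles is the IAM policy simulator. In this sketch, `role_decision` is a hypothetical helper and the role ARNs are placeholders you look up yourself, since they are not among the stack outputs.

```bash
# Hypothetical helper: print allowed, implicitDeny, or explicitDeny
# Arguments: role ARN, action name, resource ARN
role_decision() {
  aws iam simulate-principal-policy \
    --policy-source-arn "$1" \
    --action-names "$2" \
    --resource-arns "$3" \
    --query 'EvaluationResults[0].EvalDecision' \
    --output text
}

# Usage (placeholder role ARN):
#   role_decision "<ExecutionRoleArn>" secretsmanager:GetSecretValue "<AnthropicApiKeySecretArn>"
```

Given the permissions listed above, that call should be allowed for the execution role and denied for the task role. Permissions that depend on a condition key, such as the metric namespace, need `--context-entries`, which this sketch omits.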

### Network

- Uses default VPC (simplest setup)
- EFS mount targets in private subnets
- ECS tasks can access internet (for Anthropic API)
- Security group restricts EFS access to ECS tasks only
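
To verify the last point, you can print the inbound rules on each mount target's security groups. This is a minimal sketch; `efs_ingress_rules` is a hypothetical helper.

```bash
# Hypothetical helper: print inbound rules for every mount target of file system $1
efs_ingress_rules() {
  local mt groups
  for mt in $(aws efs describe-mount-targets --file-system-id "$1" \
      --query 'MountTargets[].MountTargetId' --output text); do
    groups=$(aws efs describe-mount-target-security-groups \
      --mount-target-id "$mt" --query 'SecurityGroups' --output text)
    # $groups is left unquoted so each ID becomes its own argument
    aws ec2 describe-security-groups --group-ids $groups \
      --query 'SecurityGroups[].IpPermissions[].{Port: FromPort, Groups: UserIdGroupPairs[].GroupId, Cidrs: IpRanges[].CidrIp}' \
      --output json
  done
}

# Usage: efs_ingress_rules "<EfsFileSystemId>"
```

If access is restricted as described, the rules should show only port 2049 (NFS), the ECS task security group as the source, and no CIDR ranges.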

## Monitoring

### CloudWatch Dashboards

Create custom dashboards to track:
- ECS CPU/Memory utilization
- EFS throughput and IOPS
- Custom metrics (SessionSuccess, SessionDuration)
- CloudWatch Logs Insights query results

### Alarms

Default alarms:
- High CPU (>90% for 2 periods)
- High Memory (>90% for 2 periods)

Add more as needed:
- EFS burst credits depleted
- Service unhealthy
- Task failures
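
As an example, a burst credit alarm could be prototyped from the CLI before moving it into the stack. This sketch assumes the file system uses Bursting throughput mode; the helper name, alarm name, period, and threshold are hypothetical choices.

```bash
# Hypothetical helper: alarm when EFS burst credits stay low for 2 periods
# Arguments: alarm name prefix, file system ID, threshold in bytes
create_burst_alarm() {
  aws cloudwatch put-metric-alarm \
    --alarm-name "$1-efs-burst-credits-low" \
    --namespace AWS/EFS \
    --metric-name BurstCreditBalance \
    --dimensions "Name=FileSystemId,Value=$2" \
    --statistic Minimum \
    --period 300 \
    --evaluation-periods 2 \
    --threshold "$3" \
    --comparison-operator LessThanThreshold
}

# Usage (assumed threshold of 100 GiB):
#   create_burst_alarm claude-code-dev "<EfsFileSystemId>" $((100 * 1024 * 1024 * 1024))
```

The alarm has no actions until you add `--alarm-actions`, and because CDK does not manage it, `cdk destroy` will not remove it.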

## Cleanup

### Temporary Cleanup (keep data)

```bash
# Scale down to 0 (stop spending on compute)
aws ecs update-service \
  --cluster <ClusterName> \
  --service <ServiceName> \
  --desired-count 0
```

### Full Cleanup (delete everything)

```bash
# WARNING: This deletes all data!

# 1. Backup EFS if needed
aws backup start-backup-job \
  --backup-vault-name <VaultName> \
  --resource-arn <EfsArn>

# 2. Destroy stack
cdk destroy

# 3. Manual cleanup if needed
# - Empty ECR repository
# - Delete EFS manually (if RETAIN policy)
```
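
Backup jobs run asynchronously, so destroying the stack right after starting one risks losing the data. This sketch blocks until the job ends. `backup_and_wait` is a hypothetical helper, the role ARN is a placeholder for a role that AWS Backup can assume, and the 30-second poll interval is arbitrary.

```bash
# Hypothetical helper: start a backup job and succeed only if it completes
# Arguments: vault name, EFS ARN, IAM role ARN for AWS Backup
backup_and_wait() {
  local job state
  job=$(aws backup start-backup-job \
    --backup-vault-name "$1" --resource-arn "$2" --iam-role-arn "$3" \
    --query BackupJobId --output text) || return 1
  while true; do
    state=$(aws backup describe-backup-job --backup-job-id "$job" \
      --query State --output text) || return 1
    case "$state" in
      COMPLETED) return 0 ;;
      FAILED|ABORTED|EXPIRED|PARTIAL) echo "Backup ended as $state" >&2; return 1 ;;
    esac
    sleep 30   # still pending or running (assumed poll interval)
  done
}

# Usage: backup_and_wait "<VaultName>" "<EfsArn>" "<BackupRoleArn>" && cdk destroy
```

A vault that still holds recovery points cannot be deleted, so consider sending this final backup to a vault outside the stack.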

## Contributing

When modifying infrastructure:
1. Run `npm run build` to compile TypeScript
2. Run `cdk diff` to preview changes
3. Test in dev environment first
4. Document new resources/outputs
5. Update cost estimates

## Resources

- [AWS CDK Documentation](https://docs.aws.amazon.com/cdk/)
- [ECS Best Practices](https://docs.aws.amazon.com/AmazonECS/latest/bestpracticesguide/)
- [EFS User Guide](https://docs.aws.amazon.com/efs/latest/ug/)
- [Fargate Pricing](https://aws.amazon.com/fargate/pricing/)
